Set up and govern Claude
Admin resources for rolling Claude out to your organization: identity, governance, spend, and enablement.
Start here
Read the enterprise admin guide
The four phases of an Enterprise plan rollout: technical setup, launch, enablement, and scaling adoption.
Make your rollout decisions
A self-paced course on the five decisions that shape your Claude Enterprise rollout, and how to record them in a rollout plan.
Identify and enable champions
Recruit champions in each department to model real workflows and drive adoption from inside the team.
Run structured training
Sequence kickoff sessions, role-specific workshops, and office hours for each cohort you onboard.
Share Anthropic courses
Self-paced courses your team can take on their own time. Send the catalog with your launch announcement so everyone has a place to keep learning.
Learn more
- The unified Claude experience: what admins need to know (Guide)
- Set up and manage the new unified Claude experience for your Enterprise organization (Help Center)
- Claude Cowork and unified Claude security best practices (Guide)
- What is the Enterprise plan? (Help Center)
- Claude Cowork enterprise admin guide (Guide)
- The 4 Ds of AI Fluency (Guide)
Reference
- Before you turn on single sign-on (SSO) or provisioning (Help Center)
- Set up single sign-on (SSO) (Help Center)
- Set up provisioning (Help Center)
- Roles and permissions (Help Center)
- Manage members and seats (Help Center)
- Custom data retention controls (Help Center)
- Access audit logs (Help Center)
- Usage analytics for Team and Enterprise plans (Help Center)
- Enterprise billing (Help Center)
- Restrict access with IP allowlisting (Help Center)
- Enforce tenant restrictions (Help Center)
- Configure session security settings (Help Center)
- Use connectors to extend Claude (Help Center)
- Use enterprise search (Help Center)
- Project visibility and sharing (Help Center)